---
title: Claude Sonnet 5
url: https://platform.claude.com/docs/en/models/sonnet-5/overview
description: "Claude Sonnet 5 reference: lifecycle status, model IDs on every platform, context window, output limits, pricing, and migration resources. Claude Sonnet 5 is a legacy model; Claude Sonnet 5.6 is the current Sonnet model."
---

**Legacy.** Released June 30, 2026.

Claude Sonnet 5 is still available, but consider migrating to Claude Sonnet 5.6. [See Claude Sonnet 5.6](https://platform.claude.com/docs/en/models/sonnet-5-6/overview) · [Migrate to Claude Sonnet 5.6](https://platform.claude.com/docs/en/models/sonnet-5-6/migration-guide#migrating-from-claude-sonnet-5)

Model ID: `claude-sonnet-5`

Context window: 1M tokens · Max output: 128K tokens · Input pricing: $2 / MTok · Output pricing: $10 / MTok

[Announcement](https://www.anthropic.com/news/claude-sonnet-5)

## How it compares to the current lineup

| Model | Context | Max output | Price / MTok | Thinking | Default effort | Knowledge cutoff |
| :---- | :---- | :---- | :---- | :---- | :---- | :---- |
| [Claude Fable 5.2](https://platform.claude.com/docs/en/models/fable-5-2/overview) | 1M | 128K | $8 / $40 | Adaptive (always on) | `high` | Jun 2026 |
| [Claude Opus 5.6](https://platform.claude.com/docs/en/models/opus-5-6/overview) | 1M | 128K | $4 / $20 | Adaptive (always on) | `medium` | Oct 2026 |
| [Claude Sonnet 5.6](https://platform.claude.com/docs/en/models/sonnet-5-6/overview) | 1M | 128K | $2 / $10 | Adaptive (always on) | `medium` | Oct 2026 |
| **Claude Sonnet 5** (this model) | 1M | 128K | $2 / $10 | Adaptive | `high` | Jan 2026 |
| [Claude Haiku 5.5](https://platform.claude.com/docs/en/models/haiku-5-5/overview) | 1M | 128K | From $0.10 / $0.50 | Adaptive | `medium` | Jun 2026 |

* **Context:** On the current tokenizer (introduced with Claude Opus 4.7), 1M tokens is roughly 555k words or 2.5M Unicode characters. Earlier models fit about 750k words in 1M tokens; at that earlier ratio, 200K tokens is roughly 150k words.
* **Max output:** The limit on the synchronous Messages API. On the Message Batches API, Claude Opus 5.5, Claude Opus 5, Claude Sonnet 5.5, Claude Sonnet 5, Claude Haiku 5.5, Claude Opus 4.8, Claude Opus 4.7, Claude Opus 4.6, and Claude Sonnet 4.6 support up to 300K output tokens with the `output-300k-2026-03-24` beta header.
* **Price / MTok:** Base price per million tokens, shown as input / output. Batch API requests are 50% off. Prompt cache reads cost 10% of the base input price, with two exceptions: 2.5% on Claude Fable 5.2, Claude Mythos 5.2, Claude Fable 5.1, and Claude Mythos 5.1; and 5% on Claude Opus 5.6, Claude Opus 5.5, Claude Sonnet 5.6, and Claude Sonnet 5.5. See [Pricing](https://platform.claude.com/docs/en/about-claude/pricing) for the full list.
* **Thinking:** Adaptive thinking lets the model decide how much to think, steered by `effort`. Extended thinking is the manual `budget_tokens` mode on earlier models.
* **Default effort:** The default value of the `effort` parameter on the Claude API. Models without a value don’t support the parameter.
* **Knowledge cutoff:** The reliable knowledge cutoff, meaning the date through which the model’s knowledge is most extensive and reliable.
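
The context figures above can be turned into a rough sizing check. This is a minimal sketch, assuming the approximate words-per-million ratios scale linearly and that 1M means 1,000,000 tokens. The `estimate_tokens` and `fits_in_context` helpers are hypothetical, and real token counts vary with the text.

```python
# Approximate words per 1M tokens, taken from the context note above.
WORDS_PER_MILLION_TOKENS = {
    "current": 555_000,  # tokenizer introduced with Claude Opus 4.7
    "earlier": 750_000,  # models before it
}
CONTEXT_WINDOW = 1_000_000  # assumption: 1M read as 1,000,000 tokens


def estimate_tokens(words: int, tokenizer: str = "current") -> int:
    """Hypothetical helper: rough token estimate, rounded up."""
    # Assumption: the ratio is linear in word count.
    # -(-a // b) is integer ceiling division.
    return -(-words * 1_000_000 // WORDS_PER_MILLION_TOKENS[tokenizer])


def fits_in_context(words: int, tokenizer: str = "current") -> bool:
    """Hypothetical helper: ignores room needed for the response."""
    return estimate_tokens(words, tokenizer) <= CONTEXT_WINDOW


print(estimate_tokens(150_000, "earlier"))  # 200000
print(estimate_tokens(150_000, "current"))  # 270271
print(fits_in_context(600_000, "earlier"))  # True
print(fits_in_context(600_000, "current"))  # False
```

By these ratios, the same text takes roughly 35% more tokens on the current tokenizer (750 / 555 ≈ 1.35).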

## Specifications

### Model IDs

| Platform | Model ID |
| :---- | :---- |
| Claude API | `claude-sonnet-5` |
| [Amazon Bedrock](https://platform.claude.com/docs/en/build-with-claude/claude-in-amazon-bedrock) | `anthropic.claude-sonnet-5` |
| [Amazon Bedrock (bedrock-runtime)](https://platform.claude.com/docs/en/build-with-claude/claude-on-amazon-bedrock-legacy) | `global.anthropic.claude-sonnet-5` |
| [Claude Models on Google Cloud (Google managed)](https://platform.claude.com/docs/en/build-with-claude/claude-models-on-google-cloud/google-managed) | `claude-sonnet-5` |
| [Microsoft Foundry](https://platform.claude.com/docs/en/build-with-claude/claude-in-microsoft-foundry) | `claude-sonnet-5` |
| [Claude Platform on AWS](https://platform.claude.com/docs/en/build-with-claude/claude-platform-on-aws) | `claude-sonnet-5` |
| [Claude Models on Google Cloud (Anthropic managed)](https://platform.claude.com/docs/en/build-with-claude/claude-models-on-google-cloud/anthropic-managed) | `claude-sonnet-5` |
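
Code that targets more than one platform can keep these IDs in a single lookup. In this sketch, the model IDs come from the table above, while the platform keys and the `model_id_for` helper are hypothetical names chosen for illustration.

```python
# Keys are hypothetical labels; values are the model IDs from the table.
SONNET_5_IDS = {
    "claude_api": "claude-sonnet-5",
    "bedrock": "anthropic.claude-sonnet-5",
    "bedrock_runtime": "global.anthropic.claude-sonnet-5",
    "google_cloud_google_managed": "claude-sonnet-5",
    "foundry": "claude-sonnet-5",
    "claude_platform_on_aws": "claude-sonnet-5",
    "google_cloud_anthropic_managed": "claude-sonnet-5",
}


def model_id_for(platform: str) -> str:
    """Hypothetical helper: return the ID, failing loudly on unknown platforms."""
    try:
        return SONNET_5_IDS[platform]
    except KeyError:
        raise ValueError(f"unknown platform: {platform!r}") from None


print(model_id_for("bedrock_runtime"))  # global.anthropic.claude-sonnet-5
```

Only the two Amazon Bedrock entries differ from the Claude API ID, so silently falling back to `claude-sonnet-5` would pick the wrong ID on those two platforms.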

### Pricing

| Feature | Value |
| :---- | :---- |
| Input | $2 / MTok |
| Output | $10 / MTok |
| [5m cache write](https://platform.claude.com/docs/en/build-with-claude/prompt-caching) | $2.50 / MTok |
| [1h cache write](https://platform.claude.com/docs/en/build-with-claude/prompt-caching) | $4 / MTok |
| [Cache read](https://platform.claude.com/docs/en/build-with-claude/prompt-caching) | $0.20 / MTok |
| [Batch API](https://platform.claude.com/docs/en/build-with-claude/batch-processing) | 50% discount on input and output |

[Full price list](https://platform.claude.com/docs/en/about-claude/pricing)
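
The rates above can be combined into a rough cost estimate. This is a minimal sketch: the `estimate_cost` helper, its usage keys, and the token counts are hypothetical. Batch API requests are 50% off, so the helper halves the rates for a batch job.

```python
from decimal import Decimal

# USD per million tokens, from the pricing table. Key names are hypothetical.
PRICE_PER_MTOK = {
    "input": Decimal("2.00"),
    "output": Decimal("10.00"),
    "cache_write_5m": Decimal("2.50"),
    "cache_write_1h": Decimal("4.00"),
    "cache_read": Decimal("0.20"),
}


def estimate_cost(usage: dict[str, int], batch: bool = False) -> Decimal:
    """Hypothetical helper: sum rate * tokens over each token category."""
    total = Decimal(0)
    for kind, tokens in usage.items():
        rate = PRICE_PER_MTOK[kind]
        if batch:
            rate /= 2
        total += rate * tokens / 1_000_000
    return total


job = {"input": 200_000, "output": 20_000}
print(f"${estimate_cost(job):.2f}")              # $0.60
print(f"${estimate_cost(job, batch=True):.2f}")  # $0.30

# A 100K-token prefix sent 10 times: uncached vs. one write plus nine reads.
# Assumption: all nine follow-up requests hit the cache.
uncached = {"input": 1_000_000}
cached = {"cache_write_5m": 100_000, "cache_read": 900_000}
print(f"${estimate_cost(uncached):.2f}")  # $2.00
print(f"${estimate_cost(cached):.2f}")    # $0.43
```

`Decimal` avoids the binary rounding drift that floats introduce when many small amounts are summed.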

### Capabilities

| Feature | Value |
| :---- | :---- |
| [Context window](https://platform.claude.com/docs/en/build-with-claude/context-windows) | 1M tokens |
| Max output | 128K tokens |
| [Max output (Batch API, beta)](https://platform.claude.com/docs/en/build-with-claude/batch-processing#extended-output-beta) | 300K tokens |
| [Thinking](https://platform.claude.com/docs/en/build-with-claude/thinking) | Adaptive |
| [Default effort](https://platform.claude.com/docs/en/build-with-claude/effort) | `high` |
| Input → output | Text and images → text |
| Reliable knowledge cutoff | Jan 2026 |
| Training data cutoff | Jan 2026 |
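
The sketch below shows one way these capabilities might map onto a synchronous Messages API request. The endpoint URL, the headers, and the `thinking` and `output_config.effort` field shapes follow the thinking and effort guides. The `build_message_request` helper is hypothetical.

```python
import json
import os
import urllib.request

MAX_OUTPUT_SYNC = 128_000  # 128K tokens


def build_message_request(
    api_key: str, prompt: str, max_tokens: int = 4096, effort: str = "high"
) -> urllib.request.Request:
    """Hypothetical helper: build (but do not send) a Messages request."""
    if max_tokens > MAX_OUTPUT_SYNC:
        raise ValueError(f"max_tokens exceeds the synchronous limit: {max_tokens}")
    body = {
        "model": "claude-sonnet-5",
        "max_tokens": max_tokens,
        "thinking": {"type": "adaptive"},
        "output_config": {"effort": effort},
        "messages": [{"role": "user", "content": prompt}],
    }
    return urllib.request.Request(
        "https://api.anthropic.com/v1/messages",
        data=json.dumps(body).encode("utf-8"),
        headers={
            "x-api-key": api_key,
            "anthropic-version": "2026-10-21",
            "content-type": "application/json",
        },
        method="POST",
    )


# Send only when a key is present in the environment variable.
if key := os.environ.get("ANTHROPIC_API_KEY"):
    request = build_message_request(key, "Summarize prompt caching.", effort="medium")
    with urllib.request.urlopen(request) as response:
        print(json.load(response))
```

Passing `effort` explicitly keeps the request from depending on the model's default, which differs between Claude Sonnet 5 (`high`) and Claude Sonnet 5.6 (`medium`).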

### Availability

| Feature | Value |
| :---- | :---- |
| [Status](https://platform.claude.com/docs/en/about-claude/model-deprecations) | Active (legacy) |
| Released | June 30, 2026 |
| Retirement | Not sooner than June 30, 2027 |
| Platforms | Claude API, [Amazon Bedrock](https://platform.claude.com/docs/en/build-with-claude/claude-in-amazon-bedrock), [Amazon Bedrock (bedrock-runtime)](https://platform.claude.com/docs/en/build-with-claude/claude-on-amazon-bedrock-legacy), [Claude Models on Google Cloud (Google managed)](https://platform.claude.com/docs/en/build-with-claude/claude-models-on-google-cloud/google-managed), [Microsoft Foundry](https://platform.claude.com/docs/en/build-with-claude/claude-in-microsoft-foundry), [Claude Platform on AWS](https://platform.claude.com/docs/en/build-with-claude/claude-platform-on-aws), [Claude Models on Google Cloud (Anthropic managed)](https://platform.claude.com/docs/en/build-with-claude/claude-models-on-google-cloud/anthropic-managed) |

## Good to know

* On the [Message Batches API](https://platform.claude.com/docs/en/build-with-claude/batch-processing#extended-output-beta), Claude Sonnet 5 supports up to 300K output tokens with the `output-300k-2026-03-24` beta header.
* Requests that set `temperature`, `top_p`, or `top_k` fail with a 400 error.
* Query limits and capabilities programmatically with the [Models API](https://platform.claude.com/docs/en/api/models/list).
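
The three notes above can be sketched together: drop the rejected sampling parameters, attach the beta header to a batch request, and query the Models API. Every helper name is hypothetical.

```python
import json
import os
import urllib.request

API_BASE = "https://api.anthropic.com/v1"
EXTENDED_OUTPUT_BETA = "output-300k-2026-03-24"
REJECTED_PARAMS = {"temperature", "top_p", "top_k"}  # cause a 400 error


def strip_sampling_params(params: dict) -> dict:
    """Hypothetical helper: copy params without the rejected keys."""
    return {k: v for k, v in params.items() if k not in REJECTED_PARAMS}


def base_headers(api_key: str) -> dict:
    return {"x-api-key": api_key, "anthropic-version": "2026-10-21"}


def build_batch_request(api_key: str, jobs: dict) -> urllib.request.Request:
    """Hypothetical helper: jobs maps a custom ID to Messages parameters."""
    # The body holds a list of {custom_id, params} entries.
    body = {
        "requests": [
            {"custom_id": job_id, "params": strip_sampling_params(params)}
            for job_id, params in jobs.items()
        ]
    }
    headers = base_headers(api_key)
    headers["content-type"] = "application/json"
    headers["anthropic-beta"] = EXTENDED_OUTPUT_BETA
    return urllib.request.Request(
        f"{API_BASE}/messages/batches",
        data=json.dumps(body).encode("utf-8"),
        headers=headers,
        method="POST",
    )


# Built but not sent; the leftover temperature value is removed from the body.
batch = build_batch_request("placeholder-key", {
    "long-report": {
        "model": "claude-sonnet-5",
        "max_tokens": 300_000,  # 300K tokens
        "temperature": 0.7,
        "messages": [{"role": "user", "content": "Write the full report."}],
    }
})

# List models only when a key is present in the environment variable.
if key := os.environ.get("ANTHROPIC_API_KEY"):
    listing = urllib.request.Request(f"{API_BASE}/models", headers=base_headers(key))
    with urllib.request.urlopen(listing) as response:
        for model in json.load(response)["data"]:
            print(model)
```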

## Resources

<CardGroup cols={3}>
  <Card title="Migrate to Claude Sonnet 5.6" icon="arrows-left-right" href="https://platform.claude.com/docs/en/models/sonnet-5-6/migration-guide#migrating-from-claude-sonnet-5">
    What changes when moving from Claude Sonnet 5 to Claude Sonnet 5.6.
  </Card>

  <Card title="Claude Sonnet 5.6" icon="arrow-right" href="https://platform.claude.com/docs/en/models/sonnet-5-6/overview">
    The current Sonnet model: overview, specs, and resources.
  </Card>

  <Card title="Prompting Claude Sonnet 5" icon="lightbulb" href="https://platform.claude.com/docs/en/build-with-claude/prompt-engineering/prompting-claude-sonnet-5">
    Behavioral differences and prompting patterns specific to Claude Sonnet 5.
  </Card>

  <Card title="Adaptive thinking" icon="brain" href="https://platform.claude.com/docs/en/build-with-claude/thinking/adaptive">
    Enabled by default on Claude Sonnet 5. Steer thinking depth with `effort`.
  </Card>

  <Card title="Effort" icon="sliders" href="https://platform.claude.com/docs/en/build-with-claude/effort">
    Effort defaults to `high` on the Claude API and in Claude Code. Choose a level for each workload.
  </Card>

  <Card title="Context windows" icon="stack" href="https://platform.claude.com/docs/en/build-with-claude/context-windows">
    What counts toward the 1M-token context window and how to manage it.
  </Card>
</CardGroup>

## Reference

<CardGroup cols={3}>
  <Card title="System prompt" icon="text" href="https://platform.claude.com/docs/en/release-notes/system-prompts/claude-sonnet-5">
    The system prompt Claude Sonnet 5 uses on claude.ai and in the Claude apps.
  </Card>

  <Card title="System card" icon="file" href="https://www.anthropic.com/claude-sonnet-5-system-card">
    Safety evaluations and deployment decisions for Claude Sonnet 5.
  </Card>

  <Card title="Pricing" icon="coins" href="https://platform.claude.com/docs/en/about-claude/pricing">
    Full price list, including batch discounts and prompt caching rates.
  </Card>

  <Card title="Model IDs and versioning" icon="fingerprint" href="https://platform.claude.com/docs/en/about-claude/models/model-ids-and-versions">
    How model IDs, aliases, and pinned snapshots work.
  </Card>

  <Card title="Model deprecations" icon="clock" href="https://platform.claude.com/docs/en/about-claude/model-deprecations">
    Lifecycle status and retirement commitments for every Claude model.
  </Card>
</CardGroup>